# SessionStore reference adapters

> **Reference implementations for interface validation. Not packaged, not maintained as production code.**

Reference [`SessionStore`](../../src/claude_agent_sdk/types.py) implementations.
Copy one into your project, install its backend client, and validate it with
`run_session_store_conformance`.

These adapters live in `examples/` (not `src/`) so the SDK package stays free
of heavyweight optional dependencies. They are imported and exercised by the
test suite to prove the `SessionStore` protocol generalizes beyond the
in-memory default. Each adapter here passes the full 13-contract conformance
suite.

## Validating your own adapter

When you copy an adapter into your project (or write a new one), assert it
satisfies the protocol's behavioral contracts with the shipped conformance
harness:

```python
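import pytest
from claude_agent_sdk.testing import run_session_store_conformance

from my_project.stores import MyStore  # hypothetical module holding your adapter


@pytest.mark.anyio
async def test_my_store_conformance():
    # Pass a factory that builds your store, not a store instance.
    await run_session_store_conformance(lambda: MyStore(...))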
```

## Running the example tests

Install the optional `[examples]` dependency group, then run the unit tests
(they `importorskip` so default CI is unaffected if the group isn't installed):

```bash
pip install -e '.[dev,examples]'
pytest tests/test_example_s3_session_store.py \
       tests/test_example_redis_session_store.py \
       tests/test_example_postgres_session_store.py -v
```

S3 and Redis have in-process mocks (`moto`, `fakeredis`); Postgres is
live-only. The live e2e suites for all three skip unless the corresponding
`SESSION_STORE_*` env vars are set — see each section below.

## Production checklist

These adapters are reference code. Before running one in production, work
through the relevant items below.

### All adapters

- `run_session_store_conformance` proves *correctness*, not *resilience* —
  load-test your adapter under your expected throughput.
- `append()` failures are logged and emit a `MirrorErrorMessage`; they never
  block the conversation. Monitor for these so silent mirror gaps don't go
  unnoticed.
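
A minimal load-test sketch for the first item above: it runs several
concurrent writers and reports latency percentiles. `measure_append_latency`
and `append_once` are hypothetical names; `append_once` is assumed to be a
small wrapper you write around your adapter's `append()` call.

```python
import asyncio
import statistics
import time
from collections.abc import Awaitable, Callable


async def measure_append_latency(
    append_once: Callable[[int], Awaitable[None]],  # assumption: wraps store.append()
    writers: int,
    calls_per_writer: int,
) -> dict[str, float]:
    """Run concurrent writers; report call count and p50/p95 latency in ms."""
    samples: list[float] = []

    async def writer(writer_id: int) -> None:
        # Each writer appends sequentially, like a single session would.
        for _ in range(calls_per_writer):
            start = time.perf_counter()
            await append_once(writer_id)
            samples.append((time.perf_counter() - start) * 1000)

    await asyncio.gather(*(writer(i) for i in range(writers)))

    # n=20 yields 19 cut points at 5% steps (needs at least two samples).
    cuts = statistics.quantiles(samples, n=20)
    return {"calls": len(samples), "p50_ms": cuts[9], "p95_ms": cuts[18]}
```

Mapping each `writer_id` to its own session ID and setting `writers` to your
expected concurrent session count gives a rough picture of real traffic.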

### S3

- Required IAM actions on the bucket/prefix: `s3:PutObject`, `s3:GetObject`,
  `s3:ListBucket`, `s3:DeleteObject`.
- Part-file ordering uses the **client-side wall clock**. Multiple writer
  instances with clock skew >1s may produce out-of-order `load()` results. Use
  NTP or a single writer per session.
- Consider S3 lifecycle policies for retention — the SDK never auto-deletes.
- For sessions with >1000 part files, `load()` paginates correctly but latency
  grows linearly; consider periodic compaction.
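
The IAM actions above attach to different resources: `s3:ListBucket` applies
to the bucket ARN, while the other three apply to object ARNs. A minimal
policy sketch for keys that start with `{prefix}`, as in the key layout
below; `session_store_policy` is a hypothetical helper.

```python
import json


def session_store_policy(bucket: str, prefix: str) -> dict:
    """Build an IAM policy scoped to one bucket and key prefix (hypothetical helper)."""
    return {
        "Version": "2012-10-17",
        "Statement": [
            {
                # Object-level actions target keys under the prefix.
                "Effect": "Allow",
                "Action": ["s3:PutObject", "s3:GetObject", "s3:DeleteObject"],
                "Resource": f"arn:aws:s3:::{bucket}/{prefix}*",
            },
            {
                # Listing is a bucket-level action, narrowed by the s3:prefix key.
                "Effect": "Allow",
                "Action": "s3:ListBucket",
                "Resource": f"arn:aws:s3:::{bucket}",
                "Condition": {"StringLike": {"s3:prefix": f"{prefix}*"}},
            },
        ],
    }


print(json.dumps(session_store_policy("my-claude-sessions", "transcripts"), indent=2))
```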

### Redis

- Set `maxmemory-policy noeviction` (or use a dedicated DB) — eviction will
  silently drop session data.
- Lists are unbounded; implement TTL via `EXPIRE` in a subclass if needed.
- Redis Cluster: keys with the same `{project_key}:{session_id}` prefix should
  hash to the same slot — wrap in `{...}` hash tags if using Cluster.
- If you derive `project_key` or `session_id` outside the SDK, ensure they
  cannot contain `:` (the key separator) — collisions would mix data across
  keys. The SDK's own `project_key_for_directory()` and UUID session IDs are
  already safe.
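
The last two items can be checked offline. This sketch computes a Redis
Cluster slot (CRC16 of the hash tag, or of the whole key, modulo 16384) and
rejects key parts containing `:`. `key_slot`, `safe_part`, and the sample key
values are hypothetical and not part of the adapter.

```python
from binascii import crc_hqx


def key_slot(key: str) -> int:
    """Return the Redis Cluster hash slot for a key (hypothetical helper)."""
    data = key.encode()
    start = data.find(b"{")
    if start != -1:
        end = data.find(b"}", start + 1)
        # Only a non-empty {...} section counts as a hash tag.
        if end > start + 1:
            data = data[start + 1 : end]
    return crc_hqx(data, 0) % 16384


def safe_part(value: str) -> str:
    """Reject values containing the key separator (hypothetical helper)."""
    if ":" in value:
        raise ValueError(f"key part must not contain ':': {value!r}")
    return value


project = safe_part("my-project")  # hypothetical project_key
entries_key = f"transcripts:{{{project}}}:session-1"
index_key = f"transcripts:{{{project}}}:__sessions"

# Both keys share the {my-project} tag, so they map to the same slot.
print(key_slot(entries_key) == key_slot(index_key))  # True
```

Tagging by project keeps one project's keys together while still spreading
different projects across the cluster.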

### Postgres

- Size the `asyncpg` pool ≥ expected concurrent sessions; don't share a pool
  with request-handler code that holds connections.
- `jsonb` reorders keys — contract-safe, but don't byte-compare entries.
- Add a retention job (`DELETE FROM claude_session_store WHERE mtime < ...`);
  otherwise the table grows without bound.

---

## S3 — `s3_session_store.py`

Stores transcripts as JSONL part files:

```
s3://{bucket}/{prefix}{project_key}/{session_id}/part-{epochMs13}-{rand6}.jsonl
```

Each `append()` writes a new part; `load()` lists, sorts, and concatenates
them.
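
A minimal in-memory sketch of this layout, with a plain `dict` standing in for
the bucket. The function names are the sketch's own, not the adapter's code.
It also shows how a writer with a slow clock can reorder entries.

```python
import json
import secrets


def append_part(bucket: dict, session_dir: str, entries: list, now_ms: int) -> None:
    """Write one JSONL part (hypothetical stand-in for an S3 put)."""
    name = f"part-{now_ms:013d}-{secrets.token_hex(3)}.jsonl"
    bucket[f"{session_dir}/{name}"] = "".join(json.dumps(e) + "\n" for e in entries)


def load_parts(bucket: dict, session_dir: str) -> list:
    """List parts, sort by key, and concatenate their entries."""
    keys = sorted(k for k in bucket if k.startswith(f"{session_dir}/part-"))
    return [json.loads(line) for k in keys for line in bucket[k].splitlines()]


bucket: dict = {}
append_part(bucket, "proj/s1", [{"n": 1}], now_ms=1_700_000_000_500)
# Written second, but by an instance whose clock is behind.
append_part(bucket, "proj/s1", [{"n": 2}], now_ms=1_700_000_000_100)
print(load_parts(bucket, "proj/s1"))  # [{'n': 2}, {'n': 1}]
```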

### Installation

`boto3` is **not** a dependency of `claude-agent-sdk` — install it yourself:

```bash
pip install claude-agent-sdk boto3
```

### Usage

```python
import anyio
import boto3

from claude_agent_sdk import ClaudeAgentOptions, ResultMessage, query
from my_project.stores import S3SessionStore  # your copy of s3_session_store.py

store = S3SessionStore(
    bucket="my-claude-sessions",
    prefix="transcripts",
    client=boto3.client("s3", region_name="us-east-1"),
)


async def main() -> None:
    async for message in query(
        prompt="Hello!",
        options=ClaudeAgentOptions(session_store=store),
    ):
        # Messages are mirrored to S3 automatically.
        if isinstance(message, ResultMessage) and message.subtype == "success":
            print(message.result)


anyio.run(main)
```

### Resume from S3

```python
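from claude_agent_sdk import ClaudeAgentOptions, query


async def resume_session(store) -> None:
    # `store` is an S3SessionStore, built as in the Usage example.
    async for message in query(
        prompt="Continue where we left off",
        options=ClaudeAgentOptions(
            session_store=store,
            resume="previous-session-id",
        ),
    ):
        ...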
```

### Retention

This adapter never deletes objects on its own. Configure an
[S3 lifecycle policy](https://docs.aws.amazon.com/AmazonS3/latest/userguide/object-lifecycle-mgmt.html)
on your bucket/prefix to expire transcripts according to your compliance
requirements.
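
A minimal sketch of such a rule, applied through a `boto3` S3 client. The
helper name and the rule ID are illustrative.

```python
def expire_transcripts(client, bucket: str, prefix: str, days: int) -> None:
    """Expire objects under a prefix after `days` days (hypothetical helper)."""
    client.put_bucket_lifecycle_configuration(
        Bucket=bucket,
        LifecycleConfiguration={
            "Rules": [
                {
                    "ID": "expire-session-transcripts",  # hypothetical rule ID
                    "Filter": {"Prefix": prefix},
                    "Status": "Enabled",
                    "Expiration": {"Days": days},
                }
            ]
        },
    )
```

This call replaces the bucket's existing lifecycle configuration, so merge in
any rules you already have. Expiration is per object, so a session that stays
active longer than `days` loses its oldest parts first.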

`delete()` is implemented (removes all parts for a session) but is only
called when you invoke `delete_session_via_store()` from the SDK.

Local-disk transcripts under `CLAUDE_CONFIG_DIR` are swept independently by
the CLI's `cleanupPeriodDays` setting.

### Tests

Unit tests use [`moto`](https://github.com/getmoto/moto) to mock S3
in-process:

```bash
pytest tests/test_example_s3_session_store.py -v
```

### Live S3 end-to-end

To run the live e2e suite against a real S3-compatible backend, set the
`SESSION_STORE_S3_*` env vars and the tests will un-skip. For a quick local
MinIO:

```bash
docker run -d -p 9000:9000 minio/minio server /data
# create the bucket once:
docker run --rm --network host minio/mc \
    sh -c 'mc alias set local http://localhost:9000 minioadmin minioadmin && mc mb local/test'

SESSION_STORE_S3_ENDPOINT=http://localhost:9000 \
SESSION_STORE_S3_BUCKET=test \
SESSION_STORE_S3_ACCESS_KEY=minioadmin \
SESSION_STORE_S3_SECRET_KEY=minioadmin \
    pytest tests/test_example_s3_session_store_live.py -v
```

Each run uses a random key prefix and deletes everything under it on
teardown.

This mirrors the S3 reference adapter in the TypeScript SDK's
[`examples/session-stores/s3/`](https://github.com/anthropics/claude-agent-sdk-typescript/tree/main/examples/session-stores/s3).

---

## Redis — `redis_session_store.py`

Backed by [`redis-py`](https://github.com/redis/redis-py)'s `redis.asyncio`
client.

### Installation

```bash
pip install claude-agent-sdk redis
```

### Usage

```python
import anyio
import redis.asyncio as redis
from claude_agent_sdk import ClaudeAgentOptions, ResultMessage, query

from redis_session_store import RedisSessionStore

store = RedisSessionStore(
    client=redis.Redis(host="localhost", port=6379, decode_responses=True),
    prefix="transcripts",
)


async def main() -> None:
    async for message in query(
        prompt="Hello!",
        options=ClaudeAgentOptions(session_store=store),
    ):
        # Messages are mirrored to Redis automatically.
        if isinstance(message, ResultMessage) and message.subtype == "success":
            print(message.result)


anyio.run(main)
```

The client **must** be created with `decode_responses=True`: the adapter
calls `json.loads` on each `LRANGE` element and expects `str`, not `bytes`.

### Key scheme

```
{prefix}:{project_key}:{session_id}             list   — main transcript entries (JSON each)
{prefix}:{project_key}:{session_id}:{subpath}   list   — subagent transcript entries
{prefix}:{project_key}:{session_id}:__subkeys   set    — subpaths under this session
{prefix}:{project_key}:__sessions               zset   — session_id → mtime(ms)
```

Each `append()` is an `RPUSH` plus an index update in a single `MULTI`;
`load()` is `LRANGE 0 -1`.
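
A minimal sketch of those two operations using a `redis.asyncio` client and
the key scheme above. The function names are hypothetical, and which index is
updated (`__sessions` for main entries, `__subkeys` for subpaths) is an
assumption rather than a copy of the adapter's logic.

```python
import json
import time


async def append_entries(client, prefix, project_key, session_id, entries, subpath=None):
    """RPUSH entries and update one index inside a single MULTI/EXEC."""
    if not entries:
        return  # RPUSH needs at least one value
    base = f"{prefix}:{project_key}:{session_id}"
    payload = [json.dumps(e) for e in entries]
    async with client.pipeline(transaction=True) as pipe:
        if subpath is None:
            pipe.rpush(base, *payload)
            # Assumption: main appends refresh the session's mtime score.
            mtime_ms = int(time.time() * 1000)
            pipe.zadd(f"{prefix}:{project_key}:__sessions", {session_id: mtime_ms})
        else:
            pipe.rpush(f"{base}:{subpath}", *payload)
            # Assumption: subpath appends register the subpath in __subkeys.
            pipe.sadd(f"{base}:__subkeys", subpath)
        await pipe.execute()


async def load_entries(client, key):
    """Read the whole list back (LRANGE 0 -1) and decode each entry."""
    return [json.loads(item) for item in await client.lrange(key, 0, -1)]
```

Queuing both commands in one transaction keeps other clients from seeing the
new entries without the matching index update.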

### Retention

This adapter never expires keys on its own. Configure
[Redis key expiration](https://redis.io/docs/latest/commands/expire/) or a
scheduled sweep on your prefix to expire transcripts according to your
compliance requirements.
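
A minimal sketch of a scheduled sweep for one project, driven by the
`__sessions` index. `sweep_project` is a hypothetical helper; it assumes a
`redis.asyncio` client with `decode_responses=True` and that the index score
reflects the session's last activity.

```python
async def sweep_project(client, prefix: str, project_key: str, cutoff_ms: int) -> list:
    """Delete sessions whose index score is at or below cutoff_ms (hypothetical)."""
    index = f"{prefix}:{project_key}:__sessions"
    # Assumption: the score is the session's last-activity time in epoch ms.
    stale = await client.zrangebyscore(index, "-inf", cutoff_ms)
    for session_id in stale:
        base = f"{prefix}:{project_key}:{session_id}"
        subkeys = f"{base}:__subkeys"
        subpaths = await client.smembers(subkeys)
        # Remove the main list, the subpath set, and every subagent list.
        await client.delete(base, subkeys, *(f"{base}:{s}" for s in subpaths))
        await client.zrem(index, session_id)
    return stale
```

The sweep is not atomic: a session resumed between the range query and the
delete would be removed, so keep the cutoff well beyond any plausible idle gap.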

`delete()` is implemented (cascades to subpath lists and index entries) but is
only called when you invoke `delete_session_via_store()` from the SDK.

Local-disk transcripts under `CLAUDE_CONFIG_DIR` are swept independently by the
CLI's `cleanupPeriodDays` setting.

### Resume from Redis

```python
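from claude_agent_sdk import ClaudeAgentOptions, query


async def resume_session(store) -> None:
    # `store` is a RedisSessionStore, built as in the Usage example.
    async for message in query(
        prompt="Continue where we left off",
        options=ClaudeAgentOptions(
            session_store=store,
            resume="previous-session-id",
        ),
    ):
        ...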
```

### Tests

Unit tests use [`fakeredis`](https://github.com/cunla/fakeredis-py) to mock
Redis in-process:

```bash
pytest tests/test_example_redis_session_store.py -v
```

### Live Redis end-to-end

A second test module exercises the adapter against a **real** Redis server.
It is skipped unless `SESSION_STORE_REDIS_URL` is set:

```bash
docker run -d -p 6379:6379 redis:7-alpine
SESSION_STORE_REDIS_URL=redis://localhost:6379/0 \
    pytest tests/test_example_redis_session_store_live.py -v
```

Each run writes under a random `test-{hex}` prefix and `SCAN`/`DEL`s it on
teardown.

This mirrors the `RedisSessionStore` reference implementation from the
TypeScript SDK.

---

## Postgres — `postgres_session_store.py`

Backed by [`asyncpg`](https://github.com/MagicStack/asyncpg), the native
asyncio Postgres driver.

### Installation

```bash
pip install claude-agent-sdk asyncpg
```

### Usage

```python
import asyncpg
from claude_agent_sdk import ClaudeAgentOptions, ResultMessage, query

from postgres_session_store import PostgresSessionStore

pool = await asyncpg.create_pool("postgresql://...")
store = PostgresSessionStore(pool=pool)
await store.create_schema()  # idempotent CREATE TABLE IF NOT EXISTS

async for message in query(
    prompt="Hello!",
    options=ClaudeAgentOptions(session_store=store),
):
    if isinstance(message, ResultMessage) and message.subtype == "success":
        print(message.result)
```

### Schema

One row per transcript entry; `seq` (a `bigserial`) orders entries within a
`(project_key, session_id, subpath)` key:

```sql
CREATE TABLE IF NOT EXISTS claude_session_store (
  project_key text   NOT NULL,
  session_id  text   NOT NULL,
  subpath     text   NOT NULL DEFAULT '',
  seq         bigserial,
  entry       jsonb  NOT NULL,
  mtime       bigint NOT NULL,
  PRIMARY KEY (project_key, session_id, subpath, seq)
);
CREATE INDEX IF NOT EXISTS claude_session_store_list_idx
  ON claude_session_store (project_key, session_id) WHERE subpath = '';
```

`append()` is a single multi-row `INSERT ... SELECT unnest($entries::jsonb[])`;
`load()` is `SELECT entry ... ORDER BY seq`.
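
A minimal sketch of those two queries against the schema above, using an
`asyncpg` pool. The function names are hypothetical, and `WITH ORDINALITY` is
added here to make the insert order explicit; the adapter's exact SQL may
differ.

```python
import json
import time

APPEND_SQL = """
INSERT INTO claude_session_store (project_key, session_id, subpath, entry, mtime)
SELECT $1::text, $2::text, $3::text, e, $5::bigint
FROM unnest($4::jsonb[]) WITH ORDINALITY AS t(e, ord)
ORDER BY ord
"""

LOAD_SQL = """
SELECT entry FROM claude_session_store
WHERE project_key = $1 AND session_id = $2 AND subpath = $3
ORDER BY seq
"""


async def append_rows(pool, project_key, session_id, entries, subpath=""):
    """Insert all entries in one statement (hypothetical helper)."""
    # asyncpg's default jsonb codec takes JSON text, so serialize each entry.
    payload = [json.dumps(e) for e in entries]
    mtime_ms = int(time.time() * 1000)  # assumption: mtime is the write time
    await pool.execute(APPEND_SQL, project_key, session_id, subpath, payload, mtime_ms)


async def load_rows(pool, project_key, session_id, subpath=""):
    """Return entries in seq order (hypothetical helper)."""
    rows = await pool.fetch(LOAD_SQL, project_key, session_id, subpath)
    # The default codec returns jsonb values as JSON text.
    return [json.loads(row["entry"]) for row in rows]
```

A single statement inserts the whole batch or none of it, so a failed append
leaves no partial batch behind.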

Note: this schema differs from the TypeScript SDK's Postgres reference adapter
(which defaults to table `claude_session_entries`, uses `NULL` rather than
`''` as the main-transcript subpath sentinel, and stores `created_at
TIMESTAMPTZ` rather than epoch-ms `mtime`). Sharing one Postgres table across
the two SDKs requires aligning on a single schema first.

### JSONB key ordering

Entries are stored as `jsonb`, which **reorders object keys** on read-back
(shorter keys first, then by byte order). This is explicitly allowed by the
`SessionStore` contract — `load()` requires *deep-equal*, not *byte-equal*,
returns. The SDK never byte-compares stored entries, and the `*_from_store`
read helpers hoist `"type"` to the first key when re-serializing so the SDK's
lite-parse tag scan still works. If you need byte-stable storage, switch the
column to `json` (preserves text as-is) or `text`, and change the `::jsonb[]`
cast in `append()` to match, since the cast itself reorders keys.
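
A small sketch of the difference between deep-equal and byte-equal, simulating
the `jsonb` key order in plain Python. `jsonb_order`, `hoist_type`, and the
sample entry are hypothetical and only mimic the behavior described above.

```python
import json


def jsonb_order(value):
    """Reorder object keys as jsonb does: by length, then by byte order."""
    if isinstance(value, dict):
        keys = sorted(value, key=lambda k: (len(k.encode()), k.encode()))
        return {k: jsonb_order(value[k]) for k in keys}
    if isinstance(value, list):
        return [jsonb_order(item) for item in value]
    return value


def hoist_type(entry: dict) -> dict:
    """Move "type" to the first position (hypothetical stand-in for the SDK step)."""
    if "type" not in entry:
        return dict(entry)
    return {"type": entry["type"], **entry}


entry = {"type": "user", "id": "a1", "message": "hi"}  # hypothetical entry
stored = jsonb_order(entry)

print(list(stored))                             # ['id', 'type', 'message']
print(stored == entry)                          # True (deep-equal)
print(json.dumps(stored) == json.dumps(entry))  # False (not byte-equal)
print(list(hoist_type(stored)))                 # ['type', 'id', 'message']
```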

### Retention

This adapter never deletes rows on its own. Add a scheduled
`DELETE FROM claude_session_store WHERE mtime < $cutoff` (or partition the
table by `mtime`, which requires adding `mtime` to the primary key) to expire
transcripts according to your compliance requirements. `$cutoff` is in epoch
milliseconds.
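
If each row's `mtime` is its write time (an assumption here), a per-row delete
can trim the start of a session that is still in use. This sketch instead
deletes whole sessions whose newest row is older than the cutoff, using an
`asyncpg` pool; `cutoff_ms` and `expire_sessions` are hypothetical helpers.

```python
import time

EXPIRE_SQL = """
DELETE FROM claude_session_store
WHERE (project_key, session_id) IN (
  SELECT project_key, session_id
  FROM claude_session_store
  GROUP BY project_key, session_id
  HAVING max(mtime) < $1
)
"""


def cutoff_ms(days: int, now_s: float) -> int:
    """Epoch-ms timestamp `days` days before now_s (hypothetical helper)."""
    return int((now_s - days * 86_400) * 1000)


async def expire_sessions(pool, days: int) -> str:
    """Drop idle sessions, subpath rows included; returns the command status."""
    # Assumption: mtime holds each row's write time in epoch milliseconds.
    return await pool.execute(EXPIRE_SQL, cutoff_ms(days, time.time()))
```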

`delete()` is implemented (cascades to subpath rows) but is only called when
you invoke `delete_session_via_store()` from the SDK.

Local-disk transcripts under `CLAUDE_CONFIG_DIR` are swept independently by the
CLI's `cleanupPeriodDays` setting.

### Resume from Postgres

```python
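from claude_agent_sdk import ClaudeAgentOptions, query


async def resume_session(store) -> None:
    # `store` is a PostgresSessionStore, built as in the Usage example.
    async for message in query(
        prompt="Continue where we left off",
        options=ClaudeAgentOptions(
            session_store=store,
            resume="previous-session-id",
        ),
    ):
        ...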
```

### Live Postgres end-to-end

There is no in-process Postgres mock comparable to `moto`/`fakeredis`, so the
Postgres tests run **live-only** against a real server. They skip
automatically unless `SESSION_STORE_POSTGRES_URL` is set:

```bash
docker run -d -p 5432:5432 -e POSTGRES_PASSWORD=postgres postgres:16-alpine

SESSION_STORE_POSTGRES_URL=postgresql://postgres:postgres@localhost:5432/postgres \
    pytest tests/test_example_postgres_session_store.py -v
```

Each run creates a random-suffixed table and `DROP`s it on teardown, so the
target database is left clean.
